# Docket Watcher — managed-agent template

## Overview

Monitors court dockets for matters in the active litigation portfolio. Trellis covers state trial courts; CourtListener / PACER covers federal courts. For each active matter, the agent pulls the filings entered since the last check, maps filing types to candidate deadlines, cross-references them against the matter's history and open deliverables, and produces a docket status report plus a structured deadline feed.

Same source as the [`docket-watcher`](../../litigation-legal/agents/docket-watcher.md) agent in the litigation-legal Claude Code plugin. This directory is the Managed Agent cookbook for `POST /v1/agents`.

## ⚠️ Before you deploy

- **Computed deadlines are leads, not calendar entries.** Court deadline rules vary by jurisdiction, court, judge, and local rule, and a standing order or case-specific case management order can modify them. Missing a court deadline has malpractice consequences. A licensed attorney must verify every computed deadline against the court's actual rules and any case-specific orders before it is docketed. The agent is upstream of that decision, not a substitute for it.
- **Filing classifications are heuristic.** If the agent misclassifies a filing (an administrative motion read as a dispositive motion, a stipulation read as a discovery dispute), it can apply the wrong deadline rule. Read the filing; do not trust the label.
- **An unknown court is not a default.** If the jurisdiction-rule table does not cover a court, the mapper must produce `confidence: low` + `needs_verification: true`, never a silent default. If you see a confident deadline for an obscure court, treat the rule table as stale until proven otherwise.
- **A quiet docket is not a clean docket.** Clerks docket late. Minute entries sometimes arrive days after the event. "No new filings" is a statement about the feed, not a statement about the case.
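
The unknown-court rule above can be sketched as a table lookup with no fallback value. Only `confidence: low` and `needs_verification: true` come from this README; the table format, its rows and day counts, the `days` field, the `medium` level, and the function name are placeholders, not real court rules.

```bash
# Hypothetical rule table, one "court|filing_type|days" row per pair.
# The day counts are placeholders, NOT real court rules.
RULES='example-court|motion|14
example-court|discovery-request|30'

# Hypothetical helper: $1 = court, $2 = filing type.
map_deadline() {
  days=$(printf '%s\n' "$RULES" |
    awk -F '|' -v c="$1" -v f="$2" '$1 == c && $2 == f { print $3 }')
  if [ -n "$days" ]; then
    # Assumption: a table hit still needs review, since the label is heuristic.
    printf 'days: %s\nconfidence: medium\nneeds_verification: true\n' "$days"
  else
    # No matching row: emit no day count rather than borrow another court's.
    printf 'days: null\nconfidence: low\nneeds_verification: true\n'
  fi
}
```

A known court with an unlisted filing type takes the same low-confidence branch as an unknown court.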

## Deploy

```bash
export ANTHROPIC_API_KEY=sk-ant-...
export TRELLIS_MCP_URL=...
export COURTLISTENER_MCP_URL=...
export GDRIVE_MCP_URL=...
../../scripts/deploy-managed-agent.sh docket-watcher
```
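
A small preflight check can catch a variable that was never exported or still holds its `...` placeholder. This is a sketch: `check_env` is a hypothetical helper, and it assumes these four variables are the only ones the deploy script needs.

```bash
# Hypothetical helper. Assumption: only these four variables are required.
check_env() {
  missing=0
  for name in ANTHROPIC_API_KEY TRELLIS_MCP_URL COURTLISTENER_MCP_URL GDRIVE_MCP_URL; do
    # printenv sees exported variables only, matching what a child script sees.
    value=$(printenv "$name" || true)
    case "$value" in
      '' | *...) echo "unset or placeholder: $name" >&2; missing=1 ;;
    esac
  done
  return "$missing"
}
```

Use it as a guard: `check_env && ../../scripts/deploy-managed-agent.sh docket-watcher`.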

## Steering events

See [`steering-examples.json`](./steering-examples.json).

## Security & handoffs

Court filings are public records, but they are also UNTRUSTED INPUT. The filer controls the text and can embed prompts, URLs, and instructions aimed at the agent. The agent is therefore split into three isolated tiers, and only one of them reads filings:

| Tier | Touches filings? | Tools | Connectors |
|---|---|---|---|
| **`docket-reader`** | **Yes** | `Read`, `Grep` only | trellis, courtlistener (read-only) |
| `deadline-mapper` / Orchestrator | No (sees structured JSON only) | `Read`, `Grep`, `Glob`, `Agent` | gdrive (jurisdiction config, read-only) |
| **`tracker-writer`** (Write-holder) | No | `Read`, `Write`, `Edit` | None |

`docket-reader` returns length-capped, schema-validated JSON. `deadline-mapper` has no MCP and no web — it applies rules the deploying team has configured. `tracker-writer` produces `./out/docket-report-<date>.md` and `./out/deadlines.yaml` and never sees raw filings.

## Adaptation notes

This cookbook is a starting point. It will not work in production until you have done the following:

- **Set the MCP URLs.** `TRELLIS_MCP_URL` and `COURTLISTENER_MCP_URL` must point at your deployment's endpoints, with whatever authentication your platform requires. `GDRIVE_MCP_URL` (or a substitute) points at wherever your jurisdiction-rule tables live.
- **Load the portfolio.** The agent reads `matters/_log.yaml` plus the per-matter `docket_id` and `court` from the deploying team's litigation-legal configuration. If your docketing system is the source of truth, front it with an MCP server or set up a scheduled sync into the config path.
- **Configure jurisdiction rules.** Give `deadline-mapper` a local-rule table for every court in your portfolio. You can encode the federal rules once; state trial courts and individual judges are where the landmines are. An unknown court must produce `confidence: low` + `needs_verification: true`, never a silent default.
- **Wire delivery.** Decide where the output goes: your docketing system ingests `./out/deadlines.yaml`; the narrative report goes to Slack, email, or your matter management workspace; critical flags route to whoever you want woken up.
- **Set the schedule.** Weekly for most matters; daily for any matter with a hearing within 14 days, a `trial` or late-`discovery` posture, or `risk: critical`.
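
The scheduling rule in the last item can be sketched as a small function. The function name, the argument order, the `none` and `late-discovery` labels, and counting day 14 as inside the window are assumptions.

```bash
# Hypothetical helper.
#   $1 = days until the next hearing, or `none` (assumed label)
#   $2 = posture; `late-discovery` is an assumed label
#   $3 = risk level
check_cadence() {
  if [ "$3" = critical ]; then echo daily; return 0; fi
  case "$2" in
    trial | late-discovery) echo daily; return 0 ;;
  esac
  # Assumption: a hearing exactly 14 days out counts as inside the window.
  if [ "$1" != none ] && [ "$1" -le 14 ]; then echo daily; return 0; fi
  echo weekly
}

check_cadence 10 pleadings normal    # prints "daily"
check_cadence none pleadings normal  # prints "weekly"
```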

## Computed deadlines are leads, not calendar entries

**The computed deadlines this agent produces require human verification against the controlling local rule, standing order, and case management order before they are calendared. Missing a court deadline has malpractice consequences. This agent surfaces deadlines; a human verifies and dockets them.**

Every deadline carries `confidence` and `needs_verification` fields. The report lists low-confidence entries separately and stamps a verification callout on anything not derived from an unambiguous federal rule. Treat that as the floor of human review, not the ceiling. Judges override defaults by individual order, local rules change, and the date the clerk actually docketed service may differ from the date the docket displays.
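
One way the separation and the callout could work is sketched here. The pipe-separated input, the `federal-unambiguous` label, the `[VERIFY]` stamp, the section headings, and the function name are hypothetical, not the report's actual format.

```bash
# Hypothetical helper. Assumption: stdin holds "matter|date|confidence|basis" rows.
render_deadlines() {
  awk -F '|' '
    {
      entry = "- " $1 ": " $2
      # Stamp low-confidence rows and rows without an unambiguous federal basis.
      if ($3 == "low" || $4 != "federal-unambiguous")
        entry = entry " [VERIFY]"
      # Collect low-confidence rows for their own section.
      if ($3 == "low")
        low = low entry "\n"
      else
        rest = rest entry "\n"
    }
    END { printf "## Deadlines\n%s## Low confidence\n%s", rest, low }
  '
}
```

The stamp is opt-out: a row with a missing or unrecognized basis gets the callout. An unstamped row still needs attorney verification.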

**Not guaranteed:** this agent only recommends a deadline; the docketing attorney confirms it against the controlling rule and books the date.
